---
description: Perform competitive analysis on companies or products
argument-hint: "<company or product name>"
---

Perform a comprehensive competitive analysis on: $ARGUMENTS

## Analysis Framework

### 1. Company/Product Overview
- What they do and their core value proposition
- Target market and customer segments
- Company size, funding, and key milestones

### 2. Product/Service Analysis
- Key features and capabilities
- Technology stack (if relevant)
- Pricing strategy and tiers
- User experience and reviews

### 3. Market Position
- Market share estimates
- Key competitors
- Competitive advantages (moats)
- Weaknesses and vulnerabilities

### 4. Recent Developments
- Product launches (last 12 months)
- Partnerships and acquisitions
- Leadership changes
- Funding rounds

### 5. Strategic Direction
- Publicly stated roadmap
- Analyst predictions
- Growth trajectory

## Research Approach

Use multiple researcher subagents to cover:
- Company website and official materials
- News and press coverage
- Industry analyst reports
- User reviews and feedback
- Financial information (if public)
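
One possible way to split this work is one task prompt per source category. This is a minimal sketch under that assumption: the helper `build_research_tasks`, the prompt wording, and the name `ExampleCo` are hypothetical, and launching the subagents is left out.

```python
# The five source categories listed under Research Approach.
SOURCES = [
    "Company website and official materials",
    "News and press coverage",
    "Industry analyst reports",
    "User reviews and feedback",
    "Financial information (if public)",
]


def build_research_tasks(subject: str) -> list[str]:
    """Return one researcher prompt per source category (hypothetical helper)."""
    subject = subject.strip()
    if not subject:
        raise ValueError("subject must not be empty")
    # Assumption: one subagent per category; the wording is illustrative only.
    return [f"Research {subject}. Focus on: {source}." for source in SOURCES]


if __name__ == "__main__":
    # "ExampleCo" is a hypothetical placeholder name.
    for task in build_research_tasks("ExampleCo"):
        print(task)
```

Giving each subagent its own category should reduce overlap between their findings.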

## Output Format

Create a report suitable for:
- Executive briefing (1-page summary)
- Detailed analysis (full findings)
- Comparison matrix (vs. competitors)
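
The comparison matrix could be laid out as an aligned plain-text table, which suits a `.txt` report. This is a minimal sketch, assuming criteria as rows and companies as columns; the helper `render_matrix`, the `unknown` marker, and the company names and cell values are hypothetical placeholders.

```python
def render_matrix(findings: dict[str, dict[str, str]], criteria: list[str]) -> str:
    """Render criteria as rows and companies as columns (hypothetical helper)."""
    rows = [["Criterion", *findings]]
    for criterion in criteria:
        # Assumption: missing findings are marked "unknown" rather than guessed.
        cells = [findings[name].get(criterion, "unknown") for name in findings]
        rows.append([criterion, *cells])
    # Each column is padded to the width of its longest cell.
    widths = [max(len(cell) for cell in column) for column in zip(*rows)]
    return "\n".join(
        " | ".join(cell.ljust(width) for cell, width in zip(row, widths)).rstrip()
        for row in rows
    )


if __name__ == "__main__":
    # Hypothetical placeholder entries, not real findings.
    sample = {"ExampleCo": {"Pricing": "tiered"}, "RivalCo": {}}
    print(render_matrix(sample, ["Pricing"]))
```

Marking missing cells explicitly keeps research gaps visible in the final report.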

Save the report to `files/reports/` with a descriptive file name (e.g., `competitive_analysis_[company]_[date].txt`).
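
The naming pattern can be sketched as follows. The pattern does not fix a format for `[company]` or `[date]`, so the lowercase underscore slug and the ISO 8601 date are assumptions; the helper `report_path` and the sample company name are hypothetical.

```python
import re
from datetime import date
from pathlib import Path


def report_path(company: str, day: date, base: Path = Path("files/reports")) -> Path:
    """Build competitive_analysis_[company]_[date].txt under base (hypothetical helper)."""
    # Assumption: lowercase the name, collapse each run of characters outside
    # a-z and 0-9 into one underscore, and trim underscores from both ends.
    slug = re.sub(r"[^a-z0-9]+", "_", company.lower()).strip("_")
    if not slug:
        raise ValueError("company name has no usable characters")
    # Assumption: ISO 8601 dates (YYYY-MM-DD).
    return base / f"competitive_analysis_{slug}_{day.isoformat()}.txt"


if __name__ == "__main__":
    # "Example Co., Inc." is a hypothetical placeholder name.
    print(report_path("Example Co., Inc.", date(2024, 1, 15)).as_posix())
    # prints files/reports/competitive_analysis_example_co_inc_2024-01-15.txt
```

With ISO dates, reports for the same company sort chronologically by file name.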
