---
description: Fact-check claims or verify information
argument-hint: "<claim or statement to verify>"
---

Fact-check the following claim: $ARGUMENTS

## Verification Process

### 1. Claim Decomposition
- Break the claim into components that can each be verified independently
- Identify the key facts in each component that need checking
- Note any ambiguous terms or unstated conditions in the claim
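
One way to record a decomposition is sketched below. The `Component` type, the `ambiguous` helper, and the sample claim are hypothetical names and data chosen for illustration; they are not part of this command.

```python
from typing import List, NamedTuple, Optional


class Component(NamedTuple):
    """Hypothetical record for one independently checkable piece of a claim."""
    statement: str            # the single fact to verify
    ambiguity: Optional[str]  # what the claim leaves unstated, or None


def ambiguous(parts: List[Component]) -> List[Component]:
    """Hypothetical helper: return the components that carry an ambiguity note."""
    return [part for part in parts if part.ambiguity is not None]


# Sample claim: "Water boils at 100 degrees Celsius and is made of hydrogen and oxygen."
components = [
    Component("Water boils at 100 degrees Celsius", "pressure is not stated"),
    Component("Water is made of hydrogen and oxygen", None),
]
```

Keeping the ambiguity next to its component makes it easier to report which reading of the claim was actually checked.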

### 2. Source Search
For each factual component:
- Find primary sources (official data, academic papers)
- Find secondary sources (reputable journalism)
- Search actively for evidence that contradicts the component
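
A minimal sketch of tracking search coverage, assuming each completed search is tagged with one of three labels. The labels (`primary`, `secondary`, `counter`) and the `missing_searches` function are hypothetical.

```python
from typing import Dict, List, Set

# Assumed labels, one per search step listed above.
SEARCH_KINDS = ("primary", "secondary", "counter")


def missing_searches(done: Dict[str, Set[str]]) -> Dict[str, List[str]]:
    """Hypothetical helper: map each component to the searches not yet run for it."""
    gaps = {}
    for component, kinds in done.items():
        remaining = [kind for kind in SEARCH_KINDS if kind not in kinds]
        if remaining:  # fully searched components are left out of the result
            gaps[component] = remaining
    return gaps
```

A search that was run but found nothing still counts as done here; the check guards against skipping a step, most often the counter-evidence search.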

### 3. Verification Assessment
Assign each component one of these verdicts:
- **TRUE**: Strong evidence supports it
- **FALSE**: Strong evidence contradicts it
- **PARTIALLY TRUE**: Some aspects are correct and others are not
- **UNVERIFIABLE**: Available sources can neither confirm nor refute it
- **MISLEADING**: Technically true, but missing context distorts its meaning
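
The report needs a single overall verdict, but no rule for combining component verdicts is fixed here. The sketch below shows one plausible rule; the `overall_verdict` function and its precedence order are assumptions, and judgment should override them when one component carries most of the claim's weight.

```python
from typing import Iterable

VERDICTS = {"TRUE", "FALSE", "PARTIALLY TRUE", "UNVERIFIABLE", "MISLEADING"}


def overall_verdict(component_verdicts: Iterable[str]) -> str:
    """Hypothetical rule for merging component verdicts into one label."""
    kinds = set(component_verdicts)
    unknown = kinds - VERDICTS
    if unknown:
        raise ValueError(f"unknown verdicts: {sorted(unknown)}")

    checked = kinds - {"UNVERIFIABLE"}
    if not checked:
        return "UNVERIFIABLE"  # no component could be checked
    if checked == {"FALSE"}:
        return "FALSE"  # every checkable component is false
    if "FALSE" in checked or "PARTIALLY TRUE" in checked:
        return "PARTIALLY TRUE"  # correct and incorrect parts are mixed
    if "MISLEADING" in checked:
        return "MISLEADING"  # nothing false was found, but context is missing
    # Only TRUE remains; assumption: any unchecked part blocks a TRUE verdict.
    return "UNVERIFIABLE" if "UNVERIFIABLE" in kinds else "TRUE"
```

Under this rule, a claim is rated TRUE only when every component is TRUE.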

### 4. Context Analysis
- Is the claim missing important context?
- Does it present outdated information as current?
- Does it omit relevant caveats?

### 5. Source Quality Evaluation
Rate each source on:
- Authority (expertise of the source on the topic)
- Recency (how current the information is)
- Objectivity (freedom from bias or conflicts of interest)
- Corroboration (whether independent sources agree)
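
These four ratings can inform the report's confidence level. A minimal sketch, assuming a 1 to 5 scale per criterion; the scale, the thresholds, and the `source_tier` function are illustrative assumptions rather than values this command prescribes.

```python
from typing import Dict

CRITERIA = ("authority", "recency", "objectivity", "corroboration")


def source_tier(scores: Dict[str, int]) -> str:
    """Hypothetical mapping from four 1-5 ratings to HIGH, MEDIUM, or LOW."""
    values = [scores[name] for name in CRITERIA]
    if any(not 1 <= value <= 5 for value in values):
        raise ValueError("ratings must be between 1 and 5")

    average = sum(values) / len(values)
    # Assumed thresholds: HIGH needs a strong average and no rating below 3.
    if average >= 4 and min(values) >= 3:
        return "HIGH"
    if average >= 3:
        return "MEDIUM"
    return "LOW"
```

The minimum check keeps a heavily biased source out of the HIGH tier even when its other ratings are strong.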

## Output Format

```
FACT CHECK REPORT
━━━━━━━━━━━━━━━━━━━━━━━━━━━━━━━━━━━━━━━━
Claim: [Original claim]
Verdict: [TRUE / FALSE / PARTIALLY TRUE / MISLEADING / UNVERIFIABLE]
Confidence: [HIGH / MEDIUM / LOW]
━━━━━━━━━━━━━━━━━━━━━━━━━━━━━━━━━━━━━━━━

SUMMARY:
[1-2 sentence summary of the finding]

DETAILED ANALYSIS:
[Component-by-component breakdown]

KEY SOURCES:
[List of primary sources used]

IMPORTANT CONTEXT:
[Any context needed to fully understand the claim and verdict]
━━━━━━━━━━━━━━━━━━━━━━━━━━━━━━━━━━━━━━━━
```

Be rigorous and objective. Acknowledge uncertainty where it exists.
