---
description: Research current market trends in a specific industry or domain
argument-hint: "<industry or domain>"
---

Research current market trends in: $ARGUMENTS

## Trend Analysis Framework

### 1. Current State of the Market
- Market size and growth rate
- Key players and market share
- Recent significant events
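
The growth rate and market share figures in this list can be computed consistently across sources. The following is a minimal sketch, assuming growth is reported as a compound annual growth rate (CAGR) and share is measured by revenue. The function names and all numbers are hypothetical placeholders, not real market data.

```python
def cagr(start_value: float, end_value: float, years: float) -> float:
    """Compound annual growth rate as a fraction (assumed growth metric)."""
    if start_value <= 0 or end_value <= 0 or years <= 0:
        raise ValueError("values and years must be positive")
    return (end_value / start_value) ** (1 / years) - 1


def market_share(revenues: dict[str, float], market_size: float) -> dict[str, float]:
    """Each player's revenue as a fraction of total market size (assumed basis)."""
    if market_size <= 0:
        raise ValueError("market_size must be positive")
    return {name: revenue / market_size for name, revenue in revenues.items()}


# Hypothetical figures: a market growing from 100 to 121 over two years.
print(f"{cagr(100, 121, 2):.1%}")  # prints 10.0%
# Hypothetical players in a market of size 200.
print(market_share({"Company A": 50, "Company B": 30}, 200))
```

Stating the start year, end year, and share basis next to each figure keeps numbers from different reports comparable.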

### 2. Emerging Trends (Top 5-7)
For each trend:
- What is it?
- Why is it happening now?
- Who is driving it?
- What evidence supports it?
- What is its projected impact?

### 3. Technology Trends
- New technologies entering the market
- Technology adoption curves
- Potential to disrupt existing players

### 4. Consumer and Business Behavior
- Shifting preferences
- New use cases
- Changing expectations

### 5. Regulation and Policy
- New regulations
- Policy changes
- Compliance requirements

### 6. Investment and Funding
- Segments and companies attracting capital
- Venture capital (VC) trends
- Mergers and acquisitions (M&A) activity

### 7. Expert Predictions
- Analyst forecasts
- Industry leader opinions
- Conference themes

## Research Approach

Spawn researchers to cover each of these areas:
- Industry reports and analysis
- News and recent developments
- Expert commentary and predictions
- Data and statistics
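
One way to split this work is a single brief per area, each scoped to the requested industry or domain. This is a minimal sketch under that assumption. The `build_briefs` helper, the brief wording, and the example domain are hypothetical, and the sketch only builds the briefs rather than spawning anything.

```python
# The four research areas listed in this command.
RESEARCH_AREAS = (
    "Industry reports and analysis",
    "News and recent developments",
    "Expert commentary and predictions",
    "Data and statistics",
)


def build_briefs(domain: str) -> list[str]:
    """Return one researcher brief per area (hypothetical helper and wording)."""
    domain = domain.strip()
    if not domain:
        raise ValueError("an industry or domain is required")
    # Assumption: each researcher records a source and date for every finding.
    return [
        f"{area} for {domain}. Record a source and date for every finding."
        for area in RESEARCH_AREAS
    ]


# Hypothetical domain standing in for the command argument.
for brief in build_briefs("electric vehicles"):
    print(brief)
```

Giving each researcher one area should limit overlap, and the recorded sources can feed the Sources and Methodology section of the report.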

## Output Format

Structure the report as:
1. Executive Summary (key trends at a glance)
2. Detailed Trend Analysis
3. Implications and Recommendations
4. Sources and Methodology

Include a "Trend Confidence Score" (High/Medium/Low) for each identified trend.
