---
description: Start a focused research session on any topic
argument-hint: "<topic>"
---

Research the following topic thoroughly: $ARGUMENTS

## Research Strategy

1. **Break Down the Topic**
   - Identify 2-4 key subtopics or angles to investigate
   - Choose subtopics that together cover the whole topic without overlapping

2. **Parallel Research**
   - Spawn one researcher subagent per subtopic and run them in parallel
   - Have each researcher conduct 3-7 web searches
   - Focus on authoritative, recent sources (2024-2025)

3. **Source Quality**
   - Prioritize academic papers, official documentation, and reputable news outlets
   - Cross-check claims against multiple sources
   - Note where sources conflict

4. **Output Requirements**
   - Save findings to `files/research_notes/`
   - Use clear, descriptive filenames
   - Include the source URL for every citation

5. **Synthesis**
   - After all researchers have finished, automatically spawn the `report-writer` subagent
   - Have it write a comprehensive synthesis of the research notes to `files/reports/`
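
The control flow of the steps above (fan out one researcher per subtopic, wait for all of them, then synthesize) can be sketched as follows. This is a minimal illustration, not how subagents are actually spawned: `research`, `run_researcher`, `run_report_writer`, `slugify`, and the filename pattern are all hypothetical, and plain `asyncio` coroutines stand in for the subagents.

```python
import asyncio
import re
from pathlib import Path


def slugify(text: str) -> str:
    """Hypothetical naming rule: lowercase words joined by underscores."""
    return re.sub(r"[^a-z0-9]+", "_", text.lower()).strip("_")


async def run_researcher(subtopic: str, notes_dir: Path) -> Path:
    """Hypothetical stand-in for one researcher subagent."""
    await asyncio.sleep(0)  # Placeholder for the 3-7 web searches.
    note = notes_dir / f"{slugify(subtopic)}.md"
    # The stub writes an empty skeleton; a real note holds findings and URLs.
    note.write_text(f"## {subtopic}\n\n### Sources\n", encoding="utf-8")
    return note


def run_report_writer(topic: str, notes: list[Path], reports_dir: Path) -> Path:
    """Hypothetical stand-in for report-writer; it only concatenates notes."""
    body = "\n".join(note.read_text(encoding="utf-8") for note in notes)
    report = reports_dir / f"{slugify(topic)}_report.md"
    report.write_text(f"# {topic}\n\n{body}", encoding="utf-8")
    return report


async def research(topic: str, subtopics: list[str], root: Path = Path("files")) -> Path:
    """Hypothetical orchestrator: fan out, wait, then synthesize."""
    if not 2 <= len(subtopics) <= 4:
        raise ValueError("expected 2-4 subtopics")

    notes_dir = root / "research_notes"
    reports_dir = root / "reports"
    notes_dir.mkdir(parents=True, exist_ok=True)
    reports_dir.mkdir(parents=True, exist_ok=True)

    # gather() runs the researchers concurrently and, on success, returns
    # only once every one of them has finished.
    notes = await asyncio.gather(*(run_researcher(s, notes_dir) for s in subtopics))
    return run_report_writer(topic, list(notes), reports_dir)
```

The wait on `gather()` is the important part: the report step never sees a partial set of notes.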

## Quality Standards

- Cite at least 3 sources per subtopic
- Include diverse perspectives
- Flag areas where information is uncertain or conflicting
- Note knowledge gaps for potential follow-up
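
Some of these standards can be checked mechanically. Below is a minimal sketch, assuming each note is Markdown that cites sources as plain URLs. The `check_note` function, the two required heading names, and the use of distinct domains as a rough proxy for diverse perspectives are hypothetical choices, and the sample URLs are placeholders.

```python
import re
from urllib.parse import urlparse

URL_RE = re.compile(r"https?://[^\s<>()\[\]]+")

# Hypothetical section names for flagged conflicts and follow-up items.
REQUIRED_HEADINGS = ("Uncertainties and Conflicts", "Knowledge Gaps")


def check_note(text: str, min_sources: int = 3) -> list[str]:
    """Hypothetical linter: return the standards a research note fails."""
    # A set drops repeated citations of the same URL.
    urls = {url.rstrip(".,;:") for url in URL_RE.findall(text)}
    domains = {urlparse(url).netloc.lower() for url in urls}

    problems = []
    if len(urls) < min_sources:
        problems.append(f"only {len(urls)} source(s), need {min_sources}")
    # Assumption: fewer than 2 domains suggests a narrow range of perspectives.
    if len(domains) < 2:
        problems.append("sources span fewer than 2 domains")
    for heading in REQUIRED_HEADINGS:
        pattern = rf"^#+\s*{re.escape(heading)}\s*$"
        if not re.search(pattern, text, re.MULTILINE | re.IGNORECASE):
            problems.append(f"missing section: {heading}")
    return problems


# Placeholder note with two sources and both required sections.
sample = """# Subtopic
See https://example.org/paper and https://example.com/docs.

## Uncertainties and Conflicts
## Knowledge Gaps
"""
print(check_note(sample))  # ['only 2 source(s), need 3']
```

A check like this catches only structural gaps; whether a source is authoritative or a conflict is described accurately still needs judgment.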
