---
description: Summarize all current research findings
---

Read all research notes in `files/research_notes/` and create an executive summary along with a detailed findings report.
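
A minimal sketch of what "read all research notes" could look like, so that no note is skipped. The helper name `load_notes` is hypothetical, and it assumes the notes are UTF-8 text files stored directly in the directory (no subfolders).

```python
from pathlib import Path


def load_notes(notes_dir: str = "files/research_notes") -> dict[str, str]:
    """Hypothetical helper: map each note's file name to its text."""
    # Assumption: notes are UTF-8 files at the top level of notes_dir.
    root = Path(notes_dir)
    return {
        path.name: path.read_text(encoding="utf-8")
        for path in sorted(root.iterdir())  # sort for a repeatable order
        if path.is_file()  # skip subdirectories
    }
```

Keeping the file name as the key makes it easy to trace each finding back to the note it came from.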

## Summary Requirements

### 1. Executive Overview (1 paragraph)
- What was researched
- Key findings at a glance
- Bottom-line takeaway

### 2. Key Insights (bullet points)
- The 5-7 most important findings
- Ranked by significance, most significant first
- Each one actionable, stating what the reader can do with it
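
The selection rule above can be sketched as a filter, a sort, and a cap. The `Finding` fields, the numeric `significance` score, and the `key_insights` name are all assumptions for illustration; in practice significance is a judgment call rather than a stored number.

```python
from dataclasses import dataclass


@dataclass
class Finding:  # hypothetical structure, not defined by this command
    text: str
    significance: int  # assumption: higher means more significant
    action: str  # suggested next step; empty if not actionable


def key_insights(findings: list[Finding], limit: int = 7) -> list[Finding]:
    """Hypothetical helper: top actionable findings, most significant first."""
    actionable = [f for f in findings if f.action]
    ranked = sorted(actionable, key=lambda f: f.significance, reverse=True)
    return ranked[:limit]  # cap at the upper bound of the 5-7 range
```

This sketch enforces only the upper bound; if fewer than five findings are actionable, it returns the shorter list instead of padding it.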

### 3. Detailed Findings by Topic
For each research note:
- Topic or subtopic covered
- Main findings
- Key sources used

### 4. Contradictions and Uncertainties
- Areas where sources disagreed
- Information that couldn't be verified
- Topics needing more research

### 5. Knowledge Gaps
- Questions that couldn't be answered
- Areas with limited information
- Recommended follow-up research

### 6. Source Quality Assessment
- Most reliable sources found
- Any questionable sources to note
- Overall confidence level

## Output

Create two files:
1. `files/reports/executive_summary_[timestamp].txt` - 1-page summary
2. `files/reports/detailed_findings_[timestamp].txt` - Full analysis
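
One way to build both file names, assuming they share a single timestamp. The `YYYYMMDD_HHMMSS` format and the `report_paths` name are assumptions, since `[timestamp]` does not prescribe a format.

```python
from datetime import datetime
from pathlib import Path


def report_paths(now: datetime, reports_dir: str = "files/reports") -> tuple[Path, Path]:
    """Hypothetical helper: return (executive summary, detailed findings) paths."""
    # Assumption: a sortable, filename-safe timestamp format.
    stamp = now.strftime("%Y%m%d_%H%M%S")
    root = Path(reports_dir)
    return (
        root / f"executive_summary_{stamp}.txt",
        root / f"detailed_findings_{stamp}.txt",
    )


# Compute the time once so both files carry the same timestamp.
summary_path, details_path = report_paths(datetime.now())
```

A shared timestamp keeps each summary paired with its detailed report across repeated runs.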

Use the `report-writer` subagent to format both files professionally.
