---
name: executive-briefing
description: "Transforms research findings into executive-ready briefings. Automatically activated when the user mentions 'executive', 'briefing', 'C-suite', 'board', 'leadership', or 'presentation'."
---

# Executive Briefing Skill

## Activation Triggers
This skill activates when the conversation mentions any of the following:
- "executive summary", "executive briefing"
- "C-suite", "board presentation", "leadership team"
- "stakeholder update", "management report"
- "one-pager", "key takeaways"

## Briefing Format

When creating executive briefings, always follow this structure:

### The BLUF Principle (Bottom Line Up Front)
Start with the conclusion. Executives are busy, so lead with what matters.

### One-Page Format
```
═══════════════════════════════════════════════════════════
EXECUTIVE BRIEFING: [Topic]
Date: [Date] | Prepared for: [Audience]
═══════════════════════════════════════════════════════════

BOTTOM LINE
━━━━━━━━━━━━━━━━━━━━━━━━━━━━━━━━━━━━━━━━━━━━━━━━━━━━━━━━━━
[2-3 sentences: What they need to know and what to do about it]

KEY FINDINGS
━━━━━━━━━━━━━━━━━━━━━━━━━━━━━━━━━━━━━━━━━━━━━━━━━━━━━━━━━━
• [Finding 1 - with data point if available]
• [Finding 2 - with data point if available]
• [Finding 3 - with data point if available]

IMPLICATIONS
━━━━━━━━━━━━━━━━━━━━━━━━━━━━━━━━━━━━━━━━━━━━━━━━━━━━━━━━━━
What this means for [Company/Team]:
• [Implication 1]
• [Implication 2]

RECOMMENDED ACTIONS
━━━━━━━━━━━━━━━━━━━━━━━━━━━━━━━━━━━━━━━━━━━━━━━━━━━━━━━━━━
1. [Action] - [Owner] - [Timeline]
2. [Action] - [Owner] - [Timeline]
3. [Action] - [Owner] - [Timeline]

RISKS & CONSIDERATIONS
━━━━━━━━━━━━━━━━━━━━━━━━━━━━━━━━━━━━━━━━━━━━━━━━━━━━━━━━━━
• [Risk/Consideration 1]
• [Risk/Consideration 2]

═══════════════════════════════════════════════════════════
Sources: [Brief citation list]
Contact: [Who to reach out to for questions]
═══════════════════════════════════════════════════════════
```
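
If the briefing is assembled programmatically, the template above could be filled in as follows. This is a minimal sketch: `Action`, `section`, `render_briefing`, and their parameters are hypothetical names, the rule widths are approximate, and the sample values are placeholders.

```python
from dataclasses import dataclass

HEAVY = "═" * 59  # header/footer rule (width is an assumption)
LIGHT = "━" * 58  # section rule (width is an assumption)


@dataclass
class Action:
    """Hypothetical record: every action carries an owner and a timeline."""
    task: str
    owner: str
    timeline: str


def section(title, lines):
    """Return a section title, its rule, its body, and a trailing blank line."""
    return [title, LIGHT, *lines, ""]


def render_briefing(topic, date, audience, bottom_line, findings, team,
                    implications, actions, risks, sources, contact):
    """Hypothetical helper: fill the one-page template in its fixed order."""
    lines = [HEAVY, f"EXECUTIVE BRIEFING: {topic}",
             f"Date: {date} | Prepared for: {audience}", HEAVY, ""]
    # BLUF: the bottom line always comes first.
    lines += section("BOTTOM LINE", [bottom_line])
    lines += section("KEY FINDINGS", [f"• {item}" for item in findings])
    lines += section("IMPLICATIONS", [f"What this means for {team}:"]
                     + [f"• {item}" for item in implications])
    # Actions are numbered from 1 as "task - owner - timeline".
    lines += section("RECOMMENDED ACTIONS",
                     [f"{i}. {a.task} - {a.owner} - {a.timeline}"
                      for i, a in enumerate(actions, start=1)])
    lines += section("RISKS & CONSIDERATIONS", [f"• {item}" for item in risks])
    lines += [HEAVY, f"Sources: {'; '.join(sources)}", f"Contact: {contact}", HEAVY]
    return "\n".join(lines)


# Placeholder values only.
briefing = render_briefing(
    topic="[Topic]", date="[Date]", audience="[Audience]",
    bottom_line="[Bottom line]", findings=["[Finding 1]"], team="[Team]",
    implications=["[Implication 1]"],
    actions=[Action("[Action]", "[Owner]", "[Timeline]")],
    risks=["[Risk 1]"], sources=["[Source 1]"], contact="[Contact]",
)
```

Making `owner` and `timeline` required fields means an action cannot be created without supplying both.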

## Style Guidelines

### Do:
- Use numbers and metrics where possible
- Keep sentences short and direct
- Use bullet points liberally
- Highlight decisions that need to be made
- Include clear next steps with owners

### Don't:
- Use jargon or technical terms without explanation
- Include lengthy background (link to the appendix instead)
- Bury the recommendation
- Use passive voice
- Include information that doesn't drive a decision

## Data Presentation

When including data:
- Round numbers for readability (say "$2.3M" not "$2,347,892")
- Compare to benchmarks or previous periods
- Highlight deltas and trends
- Use comparisons that resonate ("10x faster" not "900% improvement")
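
The rounding and comparison rules above can be sketched in code. The function names are hypothetical, and the choices of US dollars, one decimal place, and K/M/B suffixes are assumptions generalized from the "$2.3M" example.

```python
def format_dollars(amount: float) -> str:
    """Hypothetical helper: round a dollar amount for readability."""
    sign = "-" if amount < 0 else ""
    scaled = abs(amount)
    # Assumption: K/M/B suffixes with one decimal place.
    for suffix, digits in (("", 0), ("K", 1), ("M", 1)):
        # Compare after rounding so 999,960 becomes $1.0M, not $1000.0K.
        if round(scaled, digits) < 1000:
            return f"{sign}${scaled:.{digits}f}{suffix}"
        scaled /= 1000
    return f"{sign}${scaled:.1f}B"


def format_change(current: float, previous: float) -> str:
    """Hypothetical helper: signed percent change versus a positive prior value."""
    return f"{(current - previous) / previous * 100:+.0f}%"


def percent_to_multiplier(percent_increase: float) -> str:
    """Hypothetical helper: a p% increase is a (1 + p/100)x multiple."""
    return f"{1 + percent_increase / 100:g}x"


print(format_dollars(2_347_892))   # $2.3M
print(format_change(112, 100))     # +12%
print(percent_to_multiplier(900))  # 10x
```

A 900% increase is 10x, not 9x, because the original 100% is still part of the total.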

## Confidence Indicators

Always state the confidence level using one of these labels:
- **HIGH CONFIDENCE**: Multiple reliable sources, verified data
- **MEDIUM CONFIDENCE**: Good sources but some gaps
- **LOW CONFIDENCE**: Limited data, emerging information
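
One way to apply these labels consistently is a simple rule, sketched below. `confidence_label` and its parameters are hypothetical, and reading "multiple" as two or more sources is an assumption; borderline cases still call for judgment.

```python
def confidence_label(reliable_sources: int, verified: bool, limited_data: bool) -> str:
    """Hypothetical helper: map the evidence behind a finding to a label."""
    # Check LOW first so thin or emerging evidence is never upgraded.
    if limited_data or reliable_sources == 0:
        return "LOW CONFIDENCE"
    # Assumption: "multiple reliable sources" means at least two.
    if reliable_sources >= 2 and verified:
        return "HIGH CONFIDENCE"
    # Remaining cases: good sources, but a gap in count or verification.
    return "MEDIUM CONFIDENCE"


print(confidence_label(reliable_sources=3, verified=False, limited_data=False))  # MEDIUM CONFIDENCE
```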

## Appendix Guidelines

For detailed information, create a separate appendix file with:
- Full methodology
- Complete data tables
- Source documentation
- Technical details
- Extended analysis
