**CRITICAL: You MUST complete these steps in order. Do not skip ahead to writing code.**

If you need to fill out a PDF form, first check to see if the PDF has fillable form fields. Run this script from this file's directory:
 `python scripts/check_fillable_fields <file.pdf>`, and depending on the result go to either the "Fillable fields" or "Non-fillable fields" and follow those instructions.

# Fillable fields
If the PDF has fillable form fields:
- Run this script from this file's directory: `python scripts/extract_form_field_info.py <input.pdf> <field_info.json>`. It will create a JSON file with a list of fields in this format:
```
[
  {
    "field_id": (unique ID for the field),
    "page": (page number, 1-based),
    "rect": ([left, bottom, right, top] bounding box in PDF coordinates, y=0 is the bottom of the page),
    "type": ("text", "checkbox", "radio_group", or "choice"),
  },
  // Checkboxes have "checked_value" and "unchecked_value" properties:
  {
    "field_id": (unique ID for the field),
    "page": (page number, 1-based),
    "type": "checkbox",
    "checked_value": (Set the field to this value to check the checkbox),
    "unchecked_value": (Set the field to this value to uncheck the checkbox),
  },
  // Radio groups have a "radio_options" list with the possible choices.
  {
    "field_id": (unique ID for the field),
    "page": (page number, 1-based),
    "type": "radio_group",
    "radio_options": [
      {
        "value": (set the field to this value to select this radio option),
        "rect": (bounding box for the radio button for this option)
      },
      // Other radio options
    ]
  },
  // Multiple choice fields have a "choice_options" list with the possible choices:
  {
    "field_id": (unique ID for the field),
    "page": (page number, 1-based),
    "type": "choice",
    "choice_options": [
      {
        "value": (set the field to this value to select this option),
        "text": (display text of the option)
      },
      // Other choice options
    ],
  }
]
```
- Convert the PDF to PNGs (one image for each page) with this script (run from this file's directory):
`python scripts/convert_pdf_to_images.py <file.pdf> <output_directory>`
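Then analyze the images to determine the purpose of each form field. Convert each bounding box from PDF coordinates (y=0 at the bottom of the page) to image coordinates (y=0 at the top of the image) before matching it to what you see.
- Create a `field_values.json` file in this format with the values to be entered for each field. The `//` comments are explanatory only; JSON does not allow comments, so leave them out of the actual file: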
```
[
  {
    "field_id": "last_name", // Must match the field_id from `extract_form_field_info.py`
    "description": "The user's last name",
    "page": 1, // Must match the "page" value in field_info.json
    "value": "Simpson"
  },
  {
    "field_id": "Checkbox12",
    "description": "Checkbox to be checked if the user is 18 or over",
    "page": 1,
    "value": "/On" // If this is a checkbox, use its "checked_value" value to check it. If it's a radio button group, use one of the "value" values in "radio_options".
  },
  // more fields
]
```
- Run the `fill_fillable_fields.py` script from this file's directory to create a filled-in PDF:
`python scripts/fill_fillable_fields.py <input.pdf> <field_values.json> <output.pdf>`
This script verifies that the field IDs and values you provide are valid; if it prints error messages, correct the affected fields and run it again.
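
The steps above require converting each field's `rect` from PDF coordinates to image coordinates. A minimal sketch of that conversion, assuming an unrotated page whose origin is at (0, 0); the function name and the page and image sizes are hypothetical:

```python
def pdf_rect_to_image_box(rect, page_size, image_size):
    """Hypothetical helper: PDF [left, bottom, right, top] -> image [left, top, right, bottom].

    Assumes an unrotated page whose origin is at (0, 0).
    """
    left, bottom, right, top = rect
    page_width, page_height = page_size
    image_width, image_height = image_size

    # Pixels per PDF unit along each axis.
    x_scale = image_width / page_width
    y_scale = image_height / page_height

    # PDF y grows upward and image y grows downward, so flip against the page height.
    return [
        left * x_scale,
        (page_height - top) * y_scale,
        right * x_scale,
        (page_height - bottom) * y_scale,
    ]


# Hypothetical sizes: a 612 x 792 page rendered at 1224 x 1584 pixels.
box = pdf_rect_to_image_box([72, 700, 200, 720], (612, 792), (1224, 1584))
print(box)  # [144.0, 144.0, 400.0, 184.0]
```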

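Copying `field_id`, `page`, and the allowed values straight from `field_info.json` avoids mismatches in `field_values.json`. A minimal sketch, assuming the format shown above; `make_field_value` and the sample entries (including the `"/Off"` value) are hypothetical, and this does not replace the checks in `fill_fillable_fields.py`:

```python
import json


def make_field_value(info, description, value):
    """Hypothetical helper: build one field_values.json entry from a field_info.json entry."""
    field_type = info["type"]
    if field_type == "checkbox":
        # Treat `value` as a boolean and map it to the field's own on/off value.
        value = info["checked_value"] if value else info["unchecked_value"]
    elif field_type in ("radio_group", "choice"):
        key = "radio_options" if field_type == "radio_group" else "choice_options"
        allowed = [option["value"] for option in info[key]]
        if value not in allowed:
            raise ValueError(f"{info['field_id']}: {value!r} is not one of {allowed}")
    return {
        "field_id": info["field_id"],
        "description": description,
        "page": info["page"],
        "value": value,
    }


# Hypothetical entries; in practice, load them from field_info.json.
field_info = [
    {"field_id": "last_name", "page": 1, "type": "text"},
    {"field_id": "Checkbox12", "page": 1, "type": "checkbox",
     "checked_value": "/On", "unchecked_value": "/Off"},
]
fields_by_id = {field["field_id"]: field for field in field_info}

field_values = [
    make_field_value(fields_by_id["last_name"], "The user's last name", "Simpson"),
    make_field_value(fields_by_id["Checkbox12"], "Checked if the user is 18 or over", True),
]
print(json.dumps(field_values, indent=2))
```
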
# Non-fillable fields
If the PDF doesn't have fillable form fields, you'll need to visually determine where the data should be added and create text annotations. Follow the steps below *exactly*. You MUST perform all of them to ensure that the form is completed accurately. Details for each step follow this list.
- Convert the PDF to PNG images and determine field bounding boxes.
- Create a JSON file with field information, then create validation images showing the bounding boxes.
- Validate the bounding boxes.
- Use the bounding boxes to fill in the form.

### Step 1: Visual Analysis (REQUIRED)
- Convert the PDF to PNG images. Run this script from this file's directory:
`python scripts/convert_pdf_to_images.py <file.pdf> <output_directory>`
The script will create a PNG image for each page in the PDF.
- Carefully examine each PNG image and identify all form fields and areas where the user should enter data. For each field where the user should enter text, determine two bounding boxes: one for the field's label and one for the entry area. The label and entry bounding boxes MUST NOT INTERSECT; the entry box should include only the area where data should be entered. This area is usually immediately beside, above, or below its label. Entry bounding boxes must be tall and wide enough to contain their text.

These are some examples of form structures that you might see:

*Label inside box*
```
┌────────────────────────┐
│ Name:                  │
└────────────────────────┘
```
The input area should be to the right of the "Name" label and extend to the edge of the box.

*Label before line*
```
Email: _______________________
```
The input area should be above the line and include its entire width.

*Label under line*
```
_________________________
Name
```
The input area should be above the line and include the entire width of the line. This is common for signature and date fields.

*Label above line*
```
Please enter any special requests:
________________________________________________
```
The input area should extend from the bottom of the label to the line, and should include the entire width of the line.
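
The text layouts above reduce to simple arithmetic once you have measured the label, box, and line positions in the image. A minimal sketch, assuming `[left, top, right, bottom]` pixel boxes with y=0 at the top; the helper names, the 2-pixel `GAP`, and all measurements are hypothetical:

```python
GAP = 2  # Assumed margin in pixels that keeps the entry box clear of the label.


def entry_inside_box(box, label):
    """Label inside box: from the right of the label to the edge of the box."""
    return [label[2] + GAP, box[1], box[2], box[3]]


def entry_above_line(line_left, line_right, line_y, height):
    """Label before or under line: full line width, `height` pixels above the line."""
    return [line_left, line_y - height, line_right, line_y]


def entry_between_label_and_line(label, line_left, line_right, line_y):
    """Label above line: from the bottom of the label down to the line."""
    return [line_left, label[3] + GAP, line_right, line_y]


# Hypothetical measurements taken from a page image.
print(entry_inside_box([20, 40, 300, 70], [25, 45, 70, 65]))           # [72, 40, 300, 70]
print(entry_above_line(80, 300, 120, 20))                              # [80, 100, 300, 120]
print(entry_between_label_and_line([20, 150, 260, 168], 20, 400, 200)) # [20, 170, 400, 200]
```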

*Checkboxes*
```
Are you a US citizen? Yes □  No □
```
For checkboxes:
- Look for small square boxes (□); these are the actual checkboxes to target. They may be to the left or right of their labels.
- Distinguish between the label text ("Yes", "No") and the checkbox squares themselves.
- The entry bounding box should cover ONLY the small square, not the text label.
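
When several checkboxes share a row, each label has to be paired with the correct square. One way to do that, sketched under the assumption that you have already measured the squares and decided from the image which side of the labels they sit on; `square_for_label` and the "No" coordinates are hypothetical:

```python
def square_for_label(label, squares, side):
    """Hypothetical helper: nearest square on the label's row, on `side` ("left" or "right").

    Boxes are [left, top, right, bottom] in image pixels.
    """
    # Keep only squares that overlap the label vertically (same row).
    same_row = [s for s in squares if s[1] < label[3] and label[1] < s[3]]
    if side == "right":
        candidates = [(s[0] - label[2], s) for s in same_row if s[0] >= label[2]]
    else:
        candidates = [(label[0] - s[2], s) for s in same_row if s[2] <= label[0]]
    if not candidates:
        raise ValueError(f"no square found to the {side} of {label}")
    # The smallest horizontal gap wins.
    return min(candidates)[1]


# "Yes □  No □": the squares sit to the right of their labels.
squares = [[140, 525, 155, 540], [203, 525, 218, 540]]
print(square_for_label([100, 525, 132, 540], squares, "right"))  # [140, 525, 155, 540]
print(square_for_label([170, 525, 195, 540], squares, "right"))  # [203, 525, 218, 540]
```

The side is passed in explicitly because distance alone is ambiguous: "No" has a square on both sides.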

### Step 2: Create fields.json and validation images (REQUIRED)
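- Create a file named `fields.json` with information for the form fields and bounding boxes in this format. The `//` comments are explanatory only; JSON does not allow comments, so leave them out of the actual file: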
```
{
  "pages": [
    {
      "page_number": 1,
      "image_width": (first page image width in pixels),
      "image_height": (first page image height in pixels)
    },
    {
      "page_number": 2,
      "image_width": (second page image width in pixels),
      "image_height": (second page image height in pixels)
    }
    // additional pages
  ],
  "form_fields": [
    // Example for a text field.
    {
      "page_number": 1,
      "description": "The user's last name should be entered here",
      // Bounding boxes are [left, top, right, bottom] in image pixels (y=0 is the top of the image). The label and entry bounding boxes must not overlap.
      "field_label": "Last name",
      "label_bounding_box": [30, 125, 95, 142],
      "entry_bounding_box": [100, 125, 280, 142],
      "entry_text": {
        "text": "Johnson", // This text will be added as an annotation at the entry_bounding_box location
        "font_size": 14, // optional, defaults to 14
        "font_color": "000000" // optional, RRGGBB format, defaults to 000000 (black)
      }
    },
    // Example for a checkbox. TARGET THE SQUARE for the entry bounding box, NOT THE TEXT
    {
      "page_number": 2,
      "description": "Checkbox that should be checked if the user is over 18",
      "entry_bounding_box": [140, 525, 155, 540],  // Small box over checkbox square
      "field_label": "Yes",
      "label_bounding_box": [100, 525, 132, 540],  // Box containing "Yes" text
      // Use "X" to check a checkbox.
      "entry_text": {
        "text": "X"
      }
    }
    // additional form field entries
  ]
}
```
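
Generating the file with a JSON serializer guarantees valid syntax (no comments or trailing commas). A minimal sketch that rebuilds the two example fields; `form_field` and the image sizes are hypothetical:

```python
import json


def form_field(page, label, description, label_box, entry_box, text, **style):
    """Hypothetical helper: one form_fields entry. `style` may set font_size or font_color."""
    return {
        "page_number": page,
        "description": description,
        "field_label": label,
        "label_bounding_box": label_box,
        "entry_bounding_box": entry_box,
        "entry_text": {"text": text, **style},
    }


fields = {
    # Hypothetical sizes; use the real pixel dimensions of each PNG.
    "pages": [
        {"page_number": 1, "image_width": 773, "image_height": 1000},
        {"page_number": 2, "image_width": 773, "image_height": 1000},
    ],
    "form_fields": [
        form_field(1, "Last name", "The user's last name should be entered here",
                   [30, 125, 95, 142], [100, 125, 280, 142], "Johnson",
                   font_size=14, font_color="000000"),
        form_field(2, "Yes", "Checkbox that should be checked if the user is over 18",
                   [100, 525, 132, 540], [140, 525, 155, 540], "X"),
    ],
}

# Redirect this output to fields.json.
fields_json = json.dumps(fields, indent=2)
print(fields_json)
```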

Create validation images by running this script from this file's directory for each page:
`python scripts/create_validation_image.py <page_number> <path_to_fields.json> <input_image_path> <output_image_path>`

The validation images will have red rectangles where text should be entered, and blue rectangles covering label text.
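
Because the script handles one page per run, multi-page forms need a loop over the `pages` list. A minimal sketch; the helper names and the `page_<n>.png` / `validation_<n>.png` file names are assumptions, so check the names that `convert_pdf_to_images.py` actually produced:

```python
import json
import subprocess
import sys
from pathlib import Path


def validation_commands(fields, fields_path, image_dir):
    """Hypothetical helper: one create_validation_image.py command per page."""
    commands = []
    for page in fields["pages"]:
        number = page["page_number"]
        commands.append([
            sys.executable,
            "scripts/create_validation_image.py",
            str(number),
            str(fields_path),
            str(Path(image_dir) / f"page_{number}.png"),        # assumed input name
            str(Path(image_dir) / f"validation_{number}.png"),  # assumed output name
        ])
    return commands


def create_all_validation_images(fields_path, image_dir):
    """Run the script for every page; stop at the first failing command."""
    fields = json.loads(Path(fields_path).read_text(encoding="utf-8"))
    for command in validation_commands(fields, fields_path, image_dir):
        subprocess.run(command, check=True)
```

For example, call `create_all_validation_images("fields.json", "images")` from this file's directory, where `images` stands in for your output directory.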

### Step 3: Validate Bounding Boxes (REQUIRED)
#### Automated intersection check
- Verify that none of the bounding boxes intersect and that the entry bounding boxes are tall enough by checking `fields.json` with the `check_bounding_boxes.py` script (run from this file's directory):
`python scripts/check_bounding_boxes.py <JSON file>`

If there are errors, reanalyze the relevant fields, adjust the bounding boxes, and iterate until no errors remain. Remember: label (blue) bounding boxes should contain text labels; entry (red) boxes should not.
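
To help interpret such errors, here is a minimal sketch of what an intersection and height check can look like. It is not the source of `check_bounding_boxes.py` and does not replace running it; the function names and the rule that an entry box must be at least `font_size` tall are assumptions:

```python
from itertools import combinations


def intersects(a, b):
    """True if two [left, top, right, bottom] boxes overlap (shared edges don't count)."""
    return a[0] < b[2] and b[0] < a[2] and a[1] < b[3] and b[1] < a[3]


def find_errors(form_fields):
    """Hypothetical check: report overlapping boxes and entry boxes that are too short."""
    errors = []
    boxes = []
    for field in form_fields:
        page, label = field["page_number"], field["field_label"]
        entry = field["entry_bounding_box"]
        boxes.append((page, f"{label} label", field["label_bounding_box"]))
        boxes.append((page, f"{label} entry", entry))
        # Assumed rule: entry height must be at least the font size (default 14).
        font_size = field.get("entry_text", {}).get("font_size", 14)
        if entry[3] - entry[1] < font_size:
            errors.append(f"{label} entry is too short")
    # Boxes on different pages cannot collide, so compare within a page only.
    for (page_a, name_a, a), (page_b, name_b, b) in combinations(boxes, 2):
        if page_a == page_b and intersects(a, b):
            errors.append(f"{name_a} intersects {name_b}")
    return errors


# The entry box starts at x=90, inside the label box that ends at x=95.
bad_field = {
    "page_number": 1,
    "field_label": "Last name",
    "label_bounding_box": [30, 125, 95, 142],
    "entry_bounding_box": [90, 125, 280, 142],
    "entry_text": {"text": "Johnson"},
}
print(find_errors([bad_field]))  # ['Last name label intersects Last name entry']
```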

#### Manual image inspection
**CRITICAL: Do not proceed without visually inspecting validation images**
- Red rectangles must ONLY cover input areas
- Red rectangles MUST NOT contain any text
- Blue rectangles should contain label text
- For checkboxes:
  - Red rectangle MUST be centered on the checkbox square
  - Blue rectangle should cover the text label for the checkbox

If any rectangles look wrong, fix `fields.json`, regenerate the validation images, and verify again. Repeat this process until the bounding boxes are fully accurate.
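
When a red rectangle is off-center on its checkbox, the correction is the difference between the two centers. A minimal sketch, assuming you have measured the square's position in the page image; `recenter` and the offset box are hypothetical, and you still need to inspect the regenerated image:

```python
def center(box):
    """Center point of a [left, top, right, bottom] box."""
    return (box[0] + box[2]) / 2, (box[1] + box[3]) / 2


def recenter(entry, square):
    """Hypothetical helper: shift `entry` so it shares `square`'s center, keeping its size."""
    (entry_x, entry_y), (square_x, square_y) = center(entry), center(square)
    dx, dy = square_x - entry_x, square_y - entry_y
    return [entry[0] + dx, entry[1] + dy, entry[2] + dx, entry[3] + dy]


# The entry box sits 4 px too far right and 3 px too low.
fixed = recenter([144, 528, 159, 543], [140, 525, 155, 540])
print(fixed)  # [140.0, 525.0, 155.0, 540.0]
```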


### Step 4: Add annotations to the PDF
Run this script from this file's directory to create a filled-out PDF using the information in `fields.json`:
`python scripts/fill_pdf_form_with_annotations.py <input_pdf_path> <path_to_fields.json> <output_pdf_path>`
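
Annotations are positioned in PDF coordinates. A minimal sketch of the pixel-to-PDF mapping, assuming an unrotated page whose origin is at (0, 0); it is not the script's source, and the function name and sizes are hypothetical:

```python
def image_box_to_pdf_rect(box, image_size, page_size):
    """Hypothetical helper: image [left, top, right, bottom] -> PDF [left, bottom, right, top].

    Assumes an unrotated page whose origin is at (0, 0).
    """
    left, top, right, bottom = box
    image_width, image_height = image_size
    page_width, page_height = page_size

    # PDF units per pixel along each axis.
    x_scale = page_width / image_width
    y_scale = page_height / image_height

    # Flip the y axis: the image's top edge is the page's maximum y.
    return [
        left * x_scale,
        page_height - bottom * y_scale,
        right * x_scale,
        page_height - top * y_scale,
    ]


# Hypothetical sizes: a 1224 x 1584 pixel image of a 612 x 792 page.
rect = image_box_to_pdf_rect([100, 125, 280, 142], (1224, 1584), (612, 792))
print(rect)  # [50.0, 721.0, 140.0, 729.5]
```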
