# PDF Processing Advanced Reference

This document contains advanced PDF processing features, detailed examples, and additional libraries not covered in the main skill instructions.

## pypdfium2 Library (Apache/BSD License)

### Overview
pypdfium2 is a Python binding for PDFium (Chromium's PDF library). It renders pages to images quickly and can replace PyMuPDF for rendering and text extraction.

### Render PDF to Images
```python
import pypdfium2 as pdfium
from PIL import Image

# Load PDF
pdf = pdfium.PdfDocument("document.pdf")

# Render page to image
page = pdf[0]  # First page
bitmap = page.render(
    scale=2.0,  # 1.0 is 72 DPI, so 2.0 renders at 144 DPI
    rotation=0  # Extra rotation in degrees: 0, 90, 180, or 270
)

# Convert to PIL Image
img = bitmap.to_pil()
img.save("page_1.png", "PNG")

# Render every page to a JPEG
for i, page in enumerate(pdf):
    bitmap = page.render(scale=1.5)
    img = bitmap.to_pil().convert("RGB")  # JPEG cannot store an alpha channel
    img.save(f"page_{i+1}.jpg", "JPEG", quality=90)
```

### Extract Text with pypdfium2
```python
import pypdfium2 as pdfium

pdf = pdfium.PdfDocument("document.pdf")
for i, page in enumerate(pdf):
    text = page.get_text()
    print(f"Page {i+1} text length: {len(text)} chars")
```
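
For long documents it can help to release each page as soon as its text has been read, rather than waiting for garbage collection. The sketch below is one way to do that; `iter_page_text` is a hypothetical helper name, and it assumes the caller passes an already open `PdfDocument`.

```python
from contextlib import closing


def iter_page_text(pdf):
    """Yield (page_number, text) pairs, keeping only one page open at a time.

    Hypothetical helper. Assumption: `pdf` is an open pypdfium2 PdfDocument.
    """
    for index in range(len(pdf)):
        # closing() exits in reverse order: the text page closes before its page
        with closing(pdf[index]) as page, closing(page.get_textpage()) as textpage:
            text = textpage.get_text_range()
        yield index + 1, text  # 1-based page numbers
```

A typical call is `for number, text in iter_page_text(pdfium.PdfDocument("document.pdf")): ...`. Because it is a generator, the caller can stop early without loading the remaining pages.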

## JavaScript Libraries

### pdf-lib (MIT License)

pdf-lib creates and modifies PDF documents in any JavaScript environment. The examples here use Node.js for file access.

#### Load and Manipulate Existing PDF
```javascript
import { PDFDocument } from 'pdf-lib';
import fs from 'fs';

async function manipulatePDF() {
    // Load existing PDF
    const existingPdfBytes = fs.readFileSync('input.pdf');
    const pdfDoc = await PDFDocument.load(existingPdfBytes);

    // Get page count
    const pageCount = pdfDoc.getPageCount();
    console.log(`Document has ${pageCount} pages`);

    // Add new page
    const newPage = pdfDoc.addPage([600, 400]);
    newPage.drawText('Added by pdf-lib', {
        x: 100,
        y: 300,
        size: 16
    });

    // Save modified PDF
    const pdfBytes = await pdfDoc.save();
    fs.writeFileSync('modified.pdf', pdfBytes);
}

manipulatePDF().catch(console.error);
```

#### Create Complex PDFs from Scratch
```javascript
import { PDFDocument, rgb, StandardFonts } from 'pdf-lib';
import fs from 'fs';

async function createPDF() {
    const pdfDoc = await PDFDocument.create();

    // Add fonts
    const helveticaFont = await pdfDoc.embedFont(StandardFonts.Helvetica);
    const helveticaBold = await pdfDoc.embedFont(StandardFonts.HelveticaBold);

    // Add page
    const page = pdfDoc.addPage([595, 842]); // A4 size
    const { width, height } = page.getSize();

    // Add text with styling
    page.drawText('Invoice #12345', {
        x: 50,
        y: height - 50,
        size: 18,
        font: helveticaBold,
        color: rgb(0.2, 0.2, 0.8)
    });

    // Add rectangle (header background)
    page.drawRectangle({
        x: 40,
        y: height - 100,
        width: width - 80,
        height: 30,
        color: rgb(0.9, 0.9, 0.9)
    });

    // Add table-like content
    const items = [
        ['Item', 'Qty', 'Price', 'Total'],
        ['Widget', '2', '$50', '$100'],
        ['Gadget', '1', '$75', '$75']
    ];

    let yPos = height - 150;
    items.forEach(row => {
        let xPos = 50;
        row.forEach(cell => {
            page.drawText(cell, {
                x: xPos,
                y: yPos,
                size: 12,
                font: helveticaFont
            });
            xPos += 120;
        });
        yPos -= 25;
    });

    const pdfBytes = await pdfDoc.save();
    fs.writeFileSync('created.pdf', pdfBytes);
}

createPDF().catch(console.error);
```

## Performance Optimization Tips

### 1. For Large PDFs
- Stream or process pages incrementally instead of loading the entire PDF into memory
- Use `qpdf --split-pages` to split large files into smaller ones
- Process pages individually with pypdfium2
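
A minimal sketch of driving `qpdf --split-pages` from Python, assuming `qpdf` is on the `PATH`. The helper names, the output pattern `part-%d.pdf`, and the group size of 10 pages are illustrative choices.

```python
import subprocess


def split_command(src, out_pattern="part-%d.pdf", pages_per_file=10):
    """Build the qpdf argument list (hypothetical helper; defaults are assumptions)."""
    if pages_per_file < 1:
        raise ValueError("pages_per_file must be at least 1")
    # qpdf replaces %d in the output name with each file's page range
    return ["qpdf", f"--split-pages={pages_per_file}", src, out_pattern]


def split_pdf(src, out_pattern="part-%d.pdf", pages_per_file=10):
    """Run the split and raise if qpdf reports an error (hypothetical helper)."""
    cmd = split_command(src, out_pattern, pages_per_file)
    result = subprocess.run(cmd, capture_output=True, text=True)
    # qpdf exits with 3 when it finished with warnings, so accept that too
    if result.returncode not in (0, 3):
        raise RuntimeError(result.stderr.strip())
```

Passing the arguments as a list avoids shell quoting problems with file names that contain spaces.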

### 2. For Text Extraction
- `pdftotext -bbox-layout` is fastest for plain text extraction
- Use pdfplumber for structured data and tables
- Avoid `pypdf.extract_text()` for very large documents
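
When word positions matter, the XHTML written by `pdftotext -bbox-layout` can be parsed with the standard library. This sketch assumes poppler-utils is installed and that the output uses `<page>` elements and `<word>` elements with `xMin`, `yMin`, `xMax`, and `yMax` attributes; the class and function names are hypothetical.

```python
import subprocess
from html.parser import HTMLParser


class WordBoxParser(HTMLParser):
    """Collect (page, text, box) tuples from bbox output (hypothetical helper)."""

    def __init__(self):
        super().__init__()
        self.words = []
        self._page = 0
        self._box = None
        self._text = ""

    def handle_starttag(self, tag, attrs):
        if tag == "page":
            self._page += 1
        elif tag == "word":
            # HTMLParser lowercases attribute names, so xMin arrives as xmin
            a = dict(attrs)
            self._box = tuple(float(a[k]) for k in ("xmin", "ymin", "xmax", "ymax"))
            self._text = ""

    def handle_data(self, data):
        if self._box is not None:  # ignore text outside <word> elements
            self._text += data

    def handle_endtag(self, tag):
        if tag == "word" and self._box is not None:
            self.words.append((self._page, self._text, self._box))
            self._box = None


def parse_word_boxes(xhtml):
    parser = WordBoxParser()
    parser.feed(xhtml)
    parser.close()
    return parser.words


def word_boxes(pdf_path):
    # Assumption: pdftotext is on the PATH; "-" sends the output to stdout
    cmd = ["pdftotext", "-bbox-layout", pdf_path, "-"]
    out = subprocess.run(cmd, capture_output=True, encoding="utf-8", check=True)
    return parse_word_boxes(out.stdout)
```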

### 3. For Image Extraction
- `pdfimages` extracts embedded images directly, which is much faster than rendering whole pages
- When rendering pages, use low resolution for previews and high resolution for final output
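
PDF page sizes are measured in points (1/72 inch by default), so a render scale can be derived from either a target DPI or a pixel budget. The two helpers below are hypothetical and meant as a sketch for choosing the `scale` argument of pypdfium2's `page.render()`.

```python
POINTS_PER_INCH = 72  # default PDF user space unit


def scale_for_dpi(dpi):
    """Scale for final output at a fixed DPI (hypothetical helper)."""
    return dpi / POINTS_PER_INCH


def scale_for_preview(width_pt, height_pt, max_px):
    """Scale that fits the page's longer side into max_px pixels (hypothetical helper)."""
    return max_px / max(width_pt, height_pt)


print(scale_for_dpi(144))                # 2.0
print(scale_for_preview(595, 842, 421))  # 0.5 for an A4 page
```

The width and height can come from `page.get_size()`. Pixel count grows with the square of the scale, so doubling the DPI roughly quadruples the bitmap's memory use.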

### 4. For Form Filling
- pdf-lib maintains form structure better than most alternatives
- Before filling a form, check that each field exists, is writable, and accepts the value you plan to set
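
One possible pre-validation pass, sketched in Python rather than pdf-lib. It assumes `fields` maps each field name to a dictionary of PDF field entries (`/FT`, `/Ff`, `/V`, `/Opt`), roughly the shape returned by pypdf's `reader.get_fields()`; the function names and messages are hypothetical, and checkboxes, radio buttons, and multi-select lists are left unchecked.

```python
# Field flag bits from the /Ff entry in the PDF specification
READ_ONLY = 1 << 0
REQUIRED = 1 << 1
EDITABLE_CHOICE = 1 << 18  # combo box that also accepts free text


def choice_values(field):
    """Return allowed values; /Opt items are strings or [export, display] pairs."""
    return [opt if isinstance(opt, str) else opt[0] for opt in field.get("/Opt", [])]


def validate_form_values(fields, values):
    """Return a list of problems; an empty list means no check failed.

    Hypothetical helper. Assumption: `fields` maps names to PDF field dictionaries.
    """
    problems = [f"unknown field: {name}" for name in values if name not in fields]
    for name, field in fields.items():
        flags = int(field.get("/Ff", 0))
        if name not in values:
            # A required field is fine if the PDF already holds a value for it
            if flags & REQUIRED and not field.get("/V"):
                problems.append(f"missing required field: {name}")
        elif flags & READ_ONLY:
            problems.append(f"read-only field: {name}")
        elif field.get("/FT") == "/Ch" and not flags & EDITABLE_CHOICE:
            if values[name] not in choice_values(field):
                problems.append(f"invalid choice for {name}: {values[name]}")
    return problems
```

Collecting every problem, rather than raising on the first, lets the caller correct all inputs in a single pass.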

### 5. Memory Management
```python
# Process PDFs in chunks
def process_large_pdf(pdf_path, chunk_size=10):
    reader = PdfReader(pdf_path)
    total_pages = len(reader.pages)

    for start_idx in range(0, total_pages, chunk_size):
        end_idx = min(start_idx + chunk_size, total_pages)
        writer = PdfWriter()

        for i in range(start_idx, end_idx):
            writer.add_page(reader.pages[i])

        # Process chunk
        with open(f"chunk_{start_idx//chunk_size}.pdf", "wb") as output:
            writer.write(output)
```

## Troubleshooting Common Issues

### Encrypted PDFs
```python
# Handle password-protected PDFs
from pypdf import PdfReader

try:
    reader = PdfReader("encrypted.pdf")
    if reader.is_encrypted:
        reader.decrypt("password")
except Exception as e:
    print(f"Failed to decrypt: {e}")
```

### Corrupted PDFs
```bash
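# Report structural problems (does not modify the file)
qpdf --check corrupted.pdf

# Rewrite the file in place, recovering what qpdf can (back it up first)
qpdf --replace-input corrupted.pdf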
```
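
In a script, qpdf's exit code indicates whether a rewrite is worth attempting. A minimal sketch, assuming `qpdf` is on the `PATH`; the helper names and status labels are hypothetical, and it writes to a new file instead of using `--replace-input` so the original stays untouched.

```python
import subprocess

# qpdf exit codes: 0 = clean, 2 = errors, 3 = warnings (labels are illustrative)
QPDF_STATUS = {0: "ok", 2: "errors", 3: "warnings"}


def describe_exit_code(code):
    """Map a qpdf exit code to a label (hypothetical helper)."""
    return QPDF_STATUS.get(code, "unknown")


def run_qpdf(*args):
    """Run qpdf with the given arguments and return its status label."""
    result = subprocess.run(["qpdf", *args], capture_output=True, text=True)
    return describe_exit_code(result.returncode)


def repair_if_needed(src, dst):
    """Return the path to use next: src if clean, dst if a rewrite succeeded."""
    if run_qpdf("--check", src) == "ok":
        return src
    # Reading and rewriting the file triggers qpdf's recovery logic
    if run_qpdf(src, dst) not in ("ok", "warnings"):
        raise RuntimeError(f"qpdf could not recover {src}")
    return dst
```

A successful rewrite produces a structurally valid file, but content that was lost in the damaged original may still be missing.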

### Text Extraction Issues
```python
# Fallback to OCR for scanned PDFs
import pytesseract
from pdf2image import convert_from_path

def extract_text_with_ocr(pdf_path):
    images = convert_from_path(pdf_path)
    text = ""
    for i, image in enumerate(images):
        text += pytesseract.image_to_string(image)
    return text
```
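
OCR is slow, so for documents that mix scanned and digital pages it may be enough to run it only where normal extraction returns almost nothing. This sketch uses a simple character-count heuristic; the threshold of 25 characters and both function names are assumptions to adjust per document set.

```python
def ocr_single_page(pdf_path, page_number):
    """Render and OCR one 1-based page (hypothetical helper)."""
    # Imported here so the OCR packages are only needed when OCR actually runs
    import pytesseract
    from pdf2image import convert_from_path

    images = convert_from_path(pdf_path, first_page=page_number, last_page=page_number)
    return pytesseract.image_to_string(images[0])


def fill_missing_text(page_texts, ocr_page, min_chars=25):
    """Replace near-empty page text with OCR output (hypothetical helper).

    Assumption: fewer than min_chars non-whitespace characters suggests a scan.
    `ocr_page` takes a 1-based page number and returns its text.
    """
    result = []
    for number, text in enumerate(page_texts, start=1):
        visible = sum(not ch.isspace() for ch in text)
        result.append(text if visible >= min_chars else ocr_page(number))
    return result
```

With `texts` holding the per-page output of any extractor, a call looks like `fill_missing_text(texts, lambda n: ocr_single_page("scan.pdf", n))`.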

## License Information

- **pypdf**: BSD License
- **pdfplumber**: MIT License
- **pypdfium2**: Apache/BSD License
- **reportlab**: BSD License
- **poppler-utils**: GPL-2 License
- **qpdf**: Apache License
- **pdf-lib**: MIT License
- **pdfjs-dist**: Apache License
