---
name: pdf
description: Comprehensive PDF manipulation toolkit for extracting text and tables, creating new PDFs, merging/splitting documents, and handling forms. Use when Claude needs to fill in a PDF form or programmatically process, generate, or analyze PDF documents at scale.
license: Proprietary. LICENSE.txt has complete terms
---

# PDF Processing Guide

## Overview

This guide covers the core PDF operations (reading, merging, splitting, extracting, and creating) using Python libraries and command-line tools. For advanced features, JavaScript libraries, and detailed examples, see reference.md. To fill out a PDF form, read forms.md and follow its instructions.

## Quick Start

```python
from pypdf import PdfReader, PdfWriter

# Read a PDF
reader = PdfReader("document.pdf")
print(f"Pages: {len(reader.pages)}")

# Extract text
text = ""
for page in reader.pages:
    text += page.extract_text()
```

## Python Libraries

### pypdf - Basic Operations

#### Merge PDFs
```python
from pypdf import PdfWriter, PdfReader

writer = PdfWriter()
for pdf_file in ["doc1.pdf", "doc2.pdf", "doc3.pdf"]:
    reader = PdfReader(pdf_file)
    for page in reader.pages:
        writer.add_page(page)

with open("merged.pdf", "wb") as output:
    writer.write(output)
```
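
The loop above takes a hand-written file list. When merging a whole folder, plain string sorting puts `doc10.pdf` before `doc2.pdf`. A minimal sketch of one fix, assuming a pypdf version that provides `PdfWriter.append`; `natural_key` and `merge_folder` are hypothetical helper names.

```python
import re
from pathlib import Path


def natural_key(path):
    """Hypothetical helper: sort key that compares digit runs as numbers."""
    # Splitting on a captured group puts the digit runs at odd indexes
    parts = re.split(r"(\d+)", Path(path).name.lower())
    return [int(p) if i % 2 else p for i, p in enumerate(parts)]


def merge_folder(folder, output):
    """Hypothetical helper: merge every PDF in folder, in natural order."""
    from pypdf import PdfWriter  # Imported here so natural_key works without pypdf

    writer = PdfWriter()
    for pdf_file in sorted(Path(folder).glob("*.pdf"), key=natural_key):
        writer.append(str(pdf_file))  # Appends all pages of the file
    with open(output, "wb") as f:
        writer.write(f)


print(sorted(["doc10.pdf", "doc2.pdf", "doc1.pdf"], key=natural_key))
# ['doc1.pdf', 'doc2.pdf', 'doc10.pdf']
```

Write the output outside `folder`, otherwise a second run merges the previous result back in.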

#### Split PDF
```python
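from pypdf import PdfReader, PdfWriter

reader = PdfReader("input.pdf")

# Write each page to its own file: page_1.pdf, page_2.pdf, ...
for i, page in enumerate(reader.pages):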
    writer = PdfWriter()
    writer.add_page(page)
    with open(f"page_{i+1}.pdf", "wb") as output:
        writer.write(output)
```
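
One file per page is often too fine-grained. The same pattern can split into fixed-size chunks, as in this sketch; `chunk_ranges`, `split_in_chunks`, and the output naming scheme are assumptions for illustration.

```python
def chunk_ranges(total_pages, size):
    """Hypothetical helper: 0-based (start, stop) ranges, stop excluded."""
    return [
        (start, min(start + size, total_pages))
        for start in range(0, total_pages, size)
    ]


def split_in_chunks(path, size):
    """Hypothetical helper: write one PDF per chunk of `size` pages."""
    from pypdf import PdfReader, PdfWriter  # Only needed for the actual split

    reader = PdfReader(path)
    for start, stop in chunk_ranges(len(reader.pages), size):
        writer = PdfWriter()
        for index in range(start, stop):
            writer.add_page(reader.pages[index])
        # Assumed naming: 1-based, inclusive page numbers
        with open(f"pages{start + 1}-{stop}.pdf", "wb") as output:
            writer.write(output)


print(chunk_ranges(12, 5))  # [(0, 5), (5, 10), (10, 12)]
```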

#### Extract Metadata
```python
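from pypdf import PdfReader

reader = PdfReader("document.pdf")
meta = reader.metadata  # None if the PDF has no document information dictionary
if meta is not None:
    # Individual fields are None when they are not set
    print(f"Title: {meta.title}")
    print(f"Author: {meta.author}")
    print(f"Subject: {meta.subject}")
    print(f"Creator: {meta.creator}")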
```

#### Rotate Pages
```python
reader = PdfReader("input.pdf")
writer = PdfWriter()

page = reader.pages[0]
page.rotate(90)  # Rotate 90 degrees clockwise
writer.add_page(page)

with open("rotated.pdf", "wb") as output:
    writer.write(output)
```
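
A page's displayed orientation depends on both its media box and any rotation already stored on it. A sketch that turns landscape pages to portrait under that rule; the helper names and the choice of a clockwise turn are assumptions.

```python
def is_landscape(width, height, rotation=0):
    """Hypothetical helper: True if the page displays wider than it is tall."""
    if rotation % 180 == 90:  # 90 or 270 degrees swaps the visible sides
        width, height = height, width
    return width > height


def rotate_landscape_pages(src, dst):
    """Hypothetical helper: copy src to dst with landscape pages turned."""
    from pypdf import PdfReader, PdfWriter  # Only needed for the actual rewrite

    reader = PdfReader(src)
    writer = PdfWriter()
    for page in reader.pages:
        box = page.mediabox
        if is_landscape(box.width, box.height, page.rotation):
            page.rotate(90)  # Assumption: clockwise suits this document
        writer.add_page(page)
    with open(dst, "wb") as output:
        writer.write(output)


print(is_landscape(792, 612))      # True
print(is_landscape(792, 612, 90))  # False
```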

### pdfplumber - Text and Table Extraction

#### Extract Text with Layout
```python
import pdfplumber

with pdfplumber.open("document.pdf") as pdf:
    for page in pdf.pages:
        text = page.extract_text()
        print(text)
```
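
On multi-column pages, whole-page extraction can interleave lines from neighboring columns. One possible workaround is to crop each column with `page.crop` first. This sketch assumes equal-width columns and a page origin at (0, 0); both helper names are hypothetical.

```python
def column_boxes(width, height, columns=2):
    """Hypothetical helper: (x0, top, x1, bottom) boxes, left to right."""
    # Assumption: all columns have the same width
    edges = [width * i / columns for i in range(columns)] + [width]
    return [(edges[i], 0, edges[i + 1], height) for i in range(columns)]


def extract_columns(page, columns=2):
    """Hypothetical helper: read a pdfplumber page one column at a time."""
    boxes = column_boxes(page.width, page.height, columns)
    return "\n".join(page.crop(box).extract_text() or "" for box in boxes)


print(column_boxes(612, 792))
# [(0.0, 0, 306.0, 792), (306.0, 0, 612, 792)]
```

Call `extract_columns(page)` in place of `page.extract_text()` inside the page loop. Full-width elements such as titles are cut at the column boundary.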

#### Extract Tables
```python
import pdfplumber

with pdfplumber.open("document.pdf") as pdf:
    for i, page in enumerate(pdf.pages):
        tables = page.extract_tables()  # Each table is a list of rows
        for j, table in enumerate(tables):
            print(f"Table {j+1} on page {i+1}:")
            for row in table:
                print(row)
```
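
Each extracted table is a list of rows, and a cell may be `None` or contain line breaks. A minimal sketch that turns one such table into CSV with the standard library; `table_to_csv` and the sample rows are made up for illustration.

```python
import csv
import io


def table_to_csv(table):
    """Hypothetical helper: render a list-of-rows table as CSV text."""
    buffer = io.StringIO()
    writer = csv.writer(buffer, lineterminator="\n")
    for row in table:
        # None becomes an empty field; internal whitespace collapses to one space
        writer.writerow([" ".join((cell or "").split()) for cell in row])
    return buffer.getvalue()


# Illustrative rows in the shape returned by page.extract_tables()
sample = [["Item", "Price"], ["Widget,\nlarge", "9.99"], ["Gadget", None]]
print(table_to_csv(sample), end="")
# Item,Price
# "Widget, large",9.99
# Gadget,
```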

#### Advanced Table Extraction
```python
# Requires: pip install pdfplumber pandas openpyxl
import pandas as pd
import pdfplumber

with pdfplumber.open("document.pdf") as pdf:
    all_tables = []
    for page in pdf.pages:
        tables = page.extract_tables()
        for table in tables:
            if table:  # Skip empty tables
                # Treat the first row as the header
                df = pd.DataFrame(table[1:], columns=table[0])
                all_tables.append(df)

# Combine all tables (columns align by name, so mismatched headers leave NaN cells)
if all_tables:
    combined_df = pd.concat(all_tables, ignore_index=True)
    combined_df.to_excel("extracted_tables.xlsx", index=False)
```
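
Extracted header rows can contain `None` or repeated names, and `pd.concat` can fail when it has to align duplicate column labels. A sketch of one way to normalize the header first; `clean_header` and its naming scheme are assumptions.

```python
def clean_header(header):
    """Hypothetical helper: return non-empty, unique column names."""
    names = []
    for i, cell in enumerate(header, start=1):
        # Assumed fallback name for blank cells: column_<position>
        base = " ".join((cell or "").split()) or f"column_{i}"
        name, n = base, 1
        while name in names:  # Add a numeric suffix until the name is unused
            n += 1
            name = f"{base}_{n}"
        names.append(name)
    return names


print(clean_header(["Total\nCost", None, "Qty", "Qty"]))
# ['Total Cost', 'column_2', 'Qty', 'Qty_2']
```

Pass the result as `columns=clean_header(table[0])` when building each DataFrame.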

### reportlab - Create PDFs

#### Basic PDF Creation
```python
from reportlab.lib.pagesizes import letter
from reportlab.pdfgen import canvas

c = canvas.Canvas("hello.pdf", pagesize=letter)
width, height = letter

# Add text (units are points; the origin is the bottom-left corner)
c.drawString(100, height - 100, "Hello World!")
c.drawString(100, height - 120, "This is a PDF created with reportlab")

# Add a horizontal line from (x1, y1) to (x2, y2)
c.line(100, height - 140, 400, height - 140)

# Save
c.save()
```
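
The `height - 100` pattern converts a distance from the top edge into canvas coordinates, where y grows upward. A small sketch that does the same for positions given in inches (72 points per inch, so letter is 612 x 792 points); `from_top_left` is a hypothetical helper.

```python
POINTS_PER_INCH = 72


def from_top_left(x_in, y_in, page_height=792):
    """Hypothetical helper: inches from the top-left corner to canvas points."""
    # Assumption: the default height is US letter (11 inches)
    return x_in * POINTS_PER_INCH, page_height - y_in * POINTS_PER_INCH


print(from_top_left(1, 1.5))  # (72, 684.0)
```

With the canvas above, `c.drawString(*from_top_left(1, 1.5), "Hello World!")` places the text baseline 1.5 inches below the top edge.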

#### Create PDF with Multiple Pages
```python
from reportlab.lib.pagesizes import letter
from reportlab.platypus import SimpleDocTemplate, Paragraph, Spacer, PageBreak
from reportlab.lib.styles import getSampleStyleSheet

doc = SimpleDocTemplate("report.pdf", pagesize=letter)
styles = getSampleStyleSheet()
story = []

# Add content
title = Paragraph("Report Title", styles['Title'])
story.append(title)
story.append(Spacer(1, 12))

body = Paragraph("This is the body of the report. " * 20, styles['Normal'])
story.append(body)
story.append(PageBreak())

# Page 2
story.append(Paragraph("Page 2", styles['Heading1']))
story.append(Paragraph("Content for page 2", styles['Normal']))

# Build PDF
doc.build(story)
```
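
`Paragraph` parses its text as XML-like markup, so a raw `<` or `&` in untrusted text can be misread or break the build. A minimal sketch that escapes plain text first; `to_markup` is a hypothetical helper.

```python
from xml.sax.saxutils import escape


def to_markup(text):
    """Hypothetical helper: make plain text safe for a Paragraph."""
    # Escape &, < and > first, then keep line breaks as <br/> tags
    return escape(text).replace("\n", "<br/>")


print(to_markup("R&D <draft>\nPage 2"))
# R&amp;D &lt;draft&gt;<br/>Page 2
```

Use it as `Paragraph(to_markup(text), styles['Normal'])`.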

## Command-Line Tools

### pdftotext (poppler-utils)
```bash
# Extract text
pdftotext input.pdf output.txt

# Extract text preserving layout
pdftotext -layout input.pdf output.txt

# Extract specific pages
pdftotext -f 1 -l 5 input.pdf output.txt  # Pages 1-5
```
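
By default pdftotext ends each page with a form feed character, and `-` as the output name writes to stdout. A sketch that uses both to get per-page text from Python, assuming `pdftotext` is on `PATH`; the function names are hypothetical.

```python
import subprocess


def split_pages(text):
    """Hypothetical helper: split pdftotext output on form feeds."""
    pages = text.split("\f")
    if pages[-1] == "":  # Drop the empty piece after the final form feed
        pages.pop()
    return pages


def pdftotext_pages(path, first, last):
    """Hypothetical helper: one string per page, first..last inclusive."""
    cmd = ["pdftotext", "-layout", "-f", str(first), "-l", str(last), path, "-"]
    result = subprocess.run(cmd, capture_output=True, encoding="utf-8", check=True)
    return split_pages(result.stdout)


print(split_pages("one\ftwo\f"))  # ['one', 'two']
```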

### qpdf
```bash
# Merge PDFs
qpdf --empty --pages file1.pdf file2.pdf -- merged.pdf

# Split into page ranges ("." refers to the input file)
qpdf input.pdf --pages . 1-5 -- pages1-5.pdf
qpdf input.pdf --pages . 6-10 -- pages6-10.pdf

# Rotate pages
qpdf input.pdf output.pdf --rotate=+90:1  # Rotate page 1 by 90 degrees clockwise

# Remove a known password
qpdf --password=mypassword --decrypt encrypted.pdf decrypted.pdf
```
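
qpdf exits with status 3 when it finishes with warnings but no errors, so treating every non-zero status as failure rejects usable output. A sketch of a wrapper for the page-range command, assuming `qpdf` is on `PATH`; both function names are hypothetical.

```python
import subprocess


def extract_range_cmd(src, first, last, dst):
    """Hypothetical helper: argv for copying pages first..last into dst."""
    return ["qpdf", src, "--pages", ".", f"{first}-{last}", "--", dst]


def run_qpdf(cmd):
    """Hypothetical helper: accept success (0) and warnings only (3)."""
    result = subprocess.run(cmd, capture_output=True, text=True)
    if result.returncode not in (0, 3):
        raise RuntimeError(result.stderr.strip())
    return result


print(" ".join(extract_range_cmd("input.pdf", 1, 5, "pages1-5.pdf")))
# qpdf input.pdf --pages . 1-5 -- pages1-5.pdf
```

Passing a list instead of a shell string avoids quoting problems with file names that contain spaces.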

### pdftk (if available)
```bash
# Merge
pdftk file1.pdf file2.pdf cat output merged.pdf

# Split into one file per page (pg_0001.pdf, pg_0002.pdf, ...)
pdftk input.pdf burst

# Rotate (1east sets page 1 to 90 degrees clockwise)
pdftk input.pdf rotate 1east output rotated.pdf
```
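
Since pdftk may not be installed, a script can check which tool exists before merging. A minimal sketch built from the two merge commands in this section; `merge_command` and the preference for qpdf are assumptions.

```python
import shutil


def merge_command(inputs, output, which=shutil.which):
    """Hypothetical helper: argv for whichever merge tool is installed."""
    if which("qpdf"):  # Assumption: prefer qpdf when both are present
        return ["qpdf", "--empty", "--pages", *inputs, "--", output]
    if which("pdftk"):
        return ["pdftk", *inputs, "cat", "output", output]
    raise RuntimeError("Neither qpdf nor pdftk was found on PATH")
```

Run the result with `subprocess.run(merge_command(["file1.pdf", "file2.pdf"], "merged.pdf"))`. The `which` parameter exists only so the lookup can be swapped out in tests.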

## Common Tasks

### Extract Text from Scanned PDFs
```python
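# Requires: pip install pytesseract pdf2image
# Also requires the Tesseract binary and poppler-utils to be installed on the system
import pytesseract
from pdf2image import convert_from_path

# Convert the PDF to one image per page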
images = convert_from_path('scanned.pdf')

# OCR each page
text = ""
for i, image in enumerate(images):
    text += f"Page {i+1}:\n"
    text += pytesseract.image_to_string(image)
    text += "\n\n"

print(text)
```
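
OCR is slow, and some PDFs mix scanned pages with pages that already have a text layer. A sketch that runs OCR only where direct extraction returns almost nothing; the helper names, the 20-character threshold, and 300 DPI are assumptions to tune.

```python
def pages_needing_ocr(page_texts, min_chars=20):
    """Hypothetical helper: 1-based numbers of pages with little or no text."""
    return [
        number
        for number, text in enumerate(page_texts, start=1)
        if len((text or "").strip()) < min_chars  # Assumed threshold
    ]


def extract_with_ocr_fallback(path):
    """Hypothetical helper: one string per page, using OCR only where needed."""
    # Only needed for the actual extraction
    import pytesseract
    from pdf2image import convert_from_path
    from pypdf import PdfReader

    texts = [page.extract_text() for page in PdfReader(path).pages]
    for number in pages_needing_ocr(texts):
        # Render just this page to limit memory use
        image = convert_from_path(
            path, dpi=300, first_page=number, last_page=number
        )[0]
        texts[number - 1] = pytesseract.image_to_string(image)
    return texts


print(pages_needing_ocr(["A page with a real text layer.", "", " 3 "]))  # [2, 3]
```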

### Add Watermark
```python
from pypdf import PdfReader, PdfWriter

# Load an existing watermark (first page of watermark.pdf)
watermark = PdfReader("watermark.pdf").pages[0]

# Draw the watermark on top of every page
reader = PdfReader("document.pdf")
writer = PdfWriter()

for page in reader.pages:
    page.merge_page(watermark)
    writer.add_page(page)

with open("watermarked.pdf", "wb") as output:
    writer.write(output)
```
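
If `watermark.pdf` does not exist yet, reportlab can generate it. A minimal sketch that draws semi-transparent text along the page diagonal; the helper names, font size, gray level, and opacity are assumptions.

```python
import math


def diagonal_angle(width, height):
    """Hypothetical helper: angle of the bottom-left to top-right diagonal."""
    return math.degrees(math.atan2(height, width))


def make_watermark(text, path, width=612, height=792):
    """Hypothetical helper: write a one-page watermark PDF (letter by default)."""
    from reportlab.pdfgen import canvas  # Only needed to write the file

    c = canvas.Canvas(path, pagesize=(width, height))
    c.setFont("Helvetica", 60)  # Assumed style values
    c.setFillGray(0.5)
    c.setFillAlpha(0.3)
    c.translate(width / 2, height / 2)  # Move the origin to the page center
    c.rotate(diagonal_angle(width, height))  # Counterclockwise, in degrees
    c.drawCentredString(0, 0, text)
    c.save()
```

Call `make_watermark("DRAFT", "watermark.pdf")` before the merge step, and match `width` and `height` to the target pages so the text lands in the center.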

### Extract Images
```bash
# Using pdfimages (poppler-utils)
pdfimages -j input.pdf output_prefix

# This extracts all images as output_prefix-000.jpg, output_prefix-001.jpg, etc.
```
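
A sketch that collects everything matching the `prefix-NNN.ext` pattern in numeric order; `extracted_images` is a hypothetical helper.

```python
import re
from pathlib import Path


def extracted_images(folder, prefix):
    """Hypothetical helper: pdfimages output files, sorted by image number."""
    pattern = re.compile(rf"{re.escape(prefix)}-(\d+)\.\w+")
    matches = []
    for path in Path(folder).iterdir():
        match = pattern.fullmatch(path.name)
        if match:
            matches.append((int(match.group(1)), path))
    return [path for _, path in sorted(matches)]
```

For the command above, call `extracted_images(".", "output_prefix")`.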

### Password Protection
```python
from pypdf import PdfReader, PdfWriter

reader = PdfReader("input.pdf")
writer = PdfWriter()

for page in reader.pages:
    writer.add_page(page)

# Add password
writer.encrypt("userpassword", "ownerpassword")

with open("encrypted.pdf", "wb") as output:
    writer.write(output)
```
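
To read the file back, the reader has to be decrypted before its pages are accessed. A minimal sketch, assuming pypdf's `decrypt` returns a falsy value (`PasswordType.NOT_DECRYPTED`) when the password is wrong; `unlock` is a hypothetical helper.

```python
def unlock(reader, password):
    """Hypothetical helper: decrypt a pypdf PdfReader in place and return it."""
    # Unencrypted files pass through unchanged
    if reader.is_encrypted and not reader.decrypt(password):
        raise ValueError("Incorrect password")
    return reader
```

Use it as `reader = unlock(PdfReader("encrypted.pdf"), "userpassword")`; either the user or the owner password works.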

## Quick Reference

| Task | Best Tool | Command/Code |
|------|-----------|--------------|
| Merge PDFs | pypdf | `writer.add_page(page)` |
| Split PDFs | pypdf | One page per file |
| Extract text | pdfplumber | `page.extract_text()` |
| Extract tables | pdfplumber | `page.extract_tables()` |
| Create PDFs | reportlab | Canvas or Platypus |
| Command-line merge | qpdf | `qpdf --empty --pages ...` |
| OCR scanned PDFs | pytesseract | Convert pages to images first (pdf2image) |
| Fill PDF forms | pdf-lib or pypdf (see forms.md) | See forms.md |

## Next Steps

- For advanced pypdfium2 usage, see reference.md
- For JavaScript libraries (pdf-lib), see reference.md
- If you need to fill out a PDF form, follow the instructions in forms.md
- For troubleshooting guides, see reference.md
